# commerce-agents

This file is for agents working in this repo, including commerce-builder plugin users. The
repo is the public reference for commerce agents on Claude: a shopping agent and a merchant
agent, each on three paths (Messages API, Agent SDK, managed agents), four vertical
examples, and a Claude Code plugin.

## Layout

- `commerce-common/commerce_common/`: what both roles share; its `__init__` lists the modules.
- `shopping-agent/core/shopping_agent/`: types, `StorefrontBackend`, config, prompt, `tools/`, gates, enrichment, executor.
- `merchant-agent/core/merchant_agent/`: the merchant equivalents, plus `changes.py` and `analysis.py`.
- `*/skills/`: five flows per role, one `SKILL.md` each.
- `*/runtime-messages-api/`: `ShoppingAgent`, `MerchantAgent`, the merchant analysis delegate.
- `*/runtime-agent-sdk/`: each agent as `ClaudeAgentOptions`, with a console.
- `*/managed-agents/`: the manifest directory (with the derived `system.md`) and the role's MCP server.
- `examples/demo_common/` and `examples/web-shared/`: what the verticals' APIs and web apps share; `examples/` is the npm workspace.
- `examples/<vertical>/`: `api/`, `data/`, `storefront-web/`, `merchant-web/`; ports 8000-8003, 3000-3003, 3100-3103.
- `plugins/commerce-builder/`: six skills, four commands; `.claude-plugin/marketplace.json` points at it.
- `docs/`: `safety.md`, `backends.md`, `deployment.md`.
- `scripts/`: install, demo, smoke, screenshots, check, deploy, verify.
- `tests/`: the suites that span packages (both roles on all three paths); each package keeps its own `tests/`.

`requirements.txt` installs the seven packages and their pinned dependencies (`requirements-dev.txt`
adds pytest and ruff); `scripts/install.sh` runs that install.

## Design rules

- One model owns the conversation; a rule goes in a tool description, the prompt, or a skill, depending on how often it applies.
- The static prompt and `tools[]` are byte-identical on every turn; per-request data goes in a fenced system message after the user's message, and history is append-only. Models earlier than 5.5 use a different loop (`docs/deployment.md`, "Earlier models").
- UI consists of presentation tool calls, which the server validates, fills in, and streams as `ui` events.
- Third-party content is fenced data; writes are provenance-gated and capped in code; `checkout` charges nothing; merchant writes apply only through host approval.
- Core is domain-neutral; a vertical adds UI through `PresentationExtension` and keeps its other domain-specific code out of core.
- Each mechanism is defined once, in `commerce_common` or a role core, and shared by all three paths.
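
A minimal sketch of the static-prompt rule, using plain dicts instead of an SDK call. The
names (`fence`, `next_request`), the tag format, and the request shape
are hypothetical; the repo's own definitions may differ.

```python
import json

# Hypothetical stand-ins for a role's prompt and tools; neither varies per turn.
STATIC_PROMPT = "You are the ACME shopping agent."
TOOLS = [
    {
        "name": "search_products",
        "description": "Use when the shopper looks for items.",
        "input_schema": {"type": "object"},
    }
]


def fence(label: str, data: dict) -> str:
    """Wrap data in a labeled fence (the tag format is an assumption)."""
    # Escaping "<" keeps the JSON valid and stops the data from closing the fence early.
    body = json.dumps(data, sort_keys=True).replace("<", "\\u003c")
    return f"<{label}>\n{body}\n</{label}>"


def next_request(history: list[dict], user_text: str, context: dict) -> dict:
    """Append the user message, then the fenced context; earlier entries stay unchanged."""
    history.append({"role": "user", "content": user_text})
    history.append({"role": "system", "content": fence("request_context", context)})
    # The request shape is illustrative; list() snapshots the history for this turn.
    return {"system": STATIC_PROMPT, "tools": TOOLS, "messages": list(history)}


history: list[dict] = []
first = next_request(history, "<request 1>", {"cart_items": 0})
history.append({"role": "assistant", "content": "<reply 1>"})
second = next_request(history, "<request 2>", {"cart_items": 1})
```

In this sketch the messages of `first` are an unchanged prefix of the messages of `second`.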

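A minimal sketch of a provenance-gated, capped write. It assumes provenance means "the
backend returned this ID earlier in the session"; that reading, the cap value, and every
name here (`Session`, `GateError`, `record_results`, `add_to_cart`) are hypothetical.

```python
from dataclasses import dataclass, field

MAX_QUANTITY = 10  # Hypothetical per-product cap.


class GateError(Exception):
    """Raised when a write fails a gate (hypothetical name)."""


@dataclass
class Session:
    # IDs returned by the backend in this session (assumed meaning of provenance).
    seen_ids: set[str] = field(default_factory=set)
    cart: dict[str, int] = field(default_factory=dict)


def record_results(session: Session, product_ids: list[str]) -> None:
    """Remember which product IDs came from the backend."""
    session.seen_ids.update(product_ids)


def add_to_cart(session: Session, product_id: str, quantity: int) -> int:
    """Apply the write only if both gates pass; return the new line quantity."""
    if product_id not in session.seen_ids:
        raise GateError(f"{product_id} did not come from the backend")
    # The cap applies to the running total, so repeated calls cannot exceed it.
    total = session.cart.get(product_id, 0) + quantity
    if quantity < 1 or total > MAX_QUANTITY:
        raise GateError(f"quantity for {product_id} is outside the allowed range")
    session.cart[product_id] = total
    return total
```

Both checks run in code, so they hold whatever arguments the model passes to the tool.
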
## Fictional and original

No real company, brand, product, or person appears: the only company is ACME, with its
lines; every brand, prompt, schema, and figure is invented here. There are two exceptions:
deployment and integration targets (the README's "MCP connectors" section; platform and
SDK names in `docs/deployment.md`, the README's deploying section, and the platform tests),
and CC0 category photos listed in the `IMAGE-CREDITS.md` beside them. When in doubt,
redesign rather than rename.

## Conventions

- Python 3.11+, `ruff` (root `ruff.toml`), `pytest` (root `pytest.ini`), type hints, `pydantic` schemas; web apps are Next.js and TypeScript.
- Skill descriptions name the request class, without sample utterances; tool descriptions say when the tool applies; examples stay schematic.
- A change to prompt text, a tool description, a skill, or a fence notice requires re-deriving `system.md`; `scripts/check.py` compares the file with those sources.
- Prose: plain declarative sentences; one term per thing; each fact once, naming its module; each role in its own terms; a README says what a thing is, how to run it, and where its interfaces are; no history, dates, or process narrative; cut before restyling.
- Adding a module means updating this file and the module's README.
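
A minimal sketch of a `system.md` drift check. The header of each `system.md` says
`scripts/check.py` requires every bullet from `build_static_system` to appear verbatim in the
file or to be listed in that header. The name `drift` and its arguments are hypothetical.

```python
def drift(committed: str, bullets: list[str], listed: list[str]) -> list[str]:
    """Return the builder bullets that are neither in the file nor listed in its header.

    `listed` holds the quoted phrases the header marks as adapted or omitted.
    """
    return [
        bullet
        for bullet in bullets
        if bullet not in committed and not any(phrase in bullet for phrase in listed)
    ]
```

A non-empty result means a builder bullet is missing from `system.md` and its header does not list it.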

## Verify

```bash
ruff check . && ruff format --check . && pytest && python scripts/check.py
python scripts/verify_all.py          # adds deploy dry runs and web builds
```
