# Claude Commerce Agents

Two commerce agents built on Claude: a **shopping agent** a business embeds in its app for
customers, and a **merchant agent** its staff use to run the back office. Each is defined
once (prompt, skills, tool contracts, gates) and runs on the Messages API, the Claude Agent
SDK, and Managed Agents; four runnable verticals show both over the same libraries.

[The anatomy of effective commerce agents](https://claude.com/blog/the-anatomy-of-effective-commerce-agents)
explains the design decisions behind this repository. For customer stories, or to talk to
sales, see [claude.com/solutions/commerce](https://claude.com/solutions/commerce).

> [!NOTE]
> Every company, brand, product, and person here is fictional; the only company is ACME.
> Nothing places an order, charges a card, or changes a live listing: `checkout` renders
> the cart for the host to complete, and every merchant write is staged until a person
> approves it. Business rules, authorization, and compliance are the deployment's responsibility.

## Quick start: run the demos

Requires Python 3.11+ and Node 22. Clone, install, add a key, and run a vertical:

```bash
git clone https://github.com/anthropics/commerce-agents.git && cd commerce-agents
python3 -m venv .venv && source .venv/bin/activate
pip install -r requirements.txt       # the seven packages and their pinned dependencies
cp .env.example .env                  # add ANTHROPIC_API_KEY
(cd examples && npm ci)               # the eight web apps share one workspace
python scripts/run_demo.py retail     # API :8000 + storefront :3000
```

`--merchant` starts the merchant portal instead of the storefront, and `--all` starts both. The
verticals, with their storefront and portal ports, are `retail` (:3000, :3100), `travel` (:3001,
:3101), `telecom` (:3002, :3102), and `entertainment` (:3003, :3103); each vertical's README lists
prompts to try on both surfaces.

## Quick start: build your own

The Claude Code plugin scaffolds an agent on these packages against your systems, or reviews
an agent you already have. With the repo cloned as above (the plugin reads it as the reference):

```bash
claude plugin marketplace add anthropics/commerce-agents
claude plugin install commerce-builder@claude-commerce-agents
claude   # the next line is typed at the Claude Code prompt, not in the shell
/scaffold-commerce-agent a shopping assistant for our store
```

The command asks about your stack, repeats the plan back to you, and builds the project;
`/add-commerce-flow` and `/author-commerce-evals` continue from there, and `/review-commerce-agent`
starts from an agent that already exists ([`plugins/commerce-builder/`](plugins/commerce-builder/)).
Each command also runs when a request matches its description, so naming it is optional.

## The two agents

The **shopping agent** searches, compares, plans, fills the cart, answers order and policy
questions, and remembers what a customer tells it. Its five flows are the skills in
[`shopping-agent/skills/`](shopping-agent/skills/); a deployment implements
[`StorefrontBackend`](shopping-agent/core/shopping_agent/backend.py) over its catalog,
cart, order, and policy systems.

The **merchant agent** explains performance, maintains listings, acts on inventory and order
alerts, prices and promotes, and drafts campaigns; every write is a staged change the host's
approval surface applies. Its five flows are the skills in [`merchant-agent/skills/`](merchant-agent/skills/);
a deployment implements [`MerchantBackend`](merchant-agent/core/merchant_agent/backend.py) over
its analytics, catalog, inventory, pricing, and campaign systems.
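
The staging rule is easiest to see in code. This is a minimal sketch, assuming a price change is
the only kind of write; `StagedChange`, `ChangeQueue`, and their methods are hypothetical names,
not the `merchant_agent` types.

```python
from dataclasses import dataclass, field


@dataclass
class StagedChange:  # hypothetical shape, for illustration only
    id: int
    sku: str
    new_price_cents: int
    status: str = "staged"


@dataclass
class ChangeQueue:  # hypothetical; stands in for the host's approval surface
    live_prices: dict[str, int]
    changes: dict[int, StagedChange] = field(default_factory=dict)

    def stage(self, sku: str, new_price_cents: int) -> StagedChange:
        """Called from the agent's tool: records the change, leaves live data alone."""
        change = StagedChange(len(self.changes) + 1, sku, new_price_cents)
        self.changes[change.id] = change
        return change

    def decide(self, change_id: int, approved: bool) -> None:
        """Called only by the host, after a person approves or rejects."""
        change = self.changes[change_id]
        if change.status != "staged":
            raise ValueError(f"change {change_id} is already {change.status}")
        if approved:
            self.live_prices[change.sku] = change.new_price_cents
        change.status = "applied" if approved else "rejected"


queue = ChangeQueue(live_prices={"TENT-2P": 24900})  # made-up SKU and price
staged = queue.stage("TENT-2P", 22900)   # live price is unchanged here
queue.decide(staged.id, approved=True)   # only this call writes it
```

In this sketch the model is given a tool for `stage` and none for `decide`, so no prompt can reach
the live write.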

## Layout

| Directory | Contents | pip package, `import` name |
|---|---|---|
| [`commerce-common/`](commerce-common/) | What both roles share: config, fencing, memory, skills, grounding, presentation, executor frame, events | `commerce-common`, `commerce_common` |
| [`shopping-agent/core/`](shopping-agent/core/) | Shopping types, `StorefrontBackend`, prompt, tool contracts, gates, executor | `shopping-agent-core`, `shopping_agent` |
| [`shopping-agent/runtime-messages-api/`](shopping-agent/runtime-messages-api/) | `ShoppingAgent`, the turn loop on the Messages API | `shopping-agent-runtime`, `shopping_agent_runtime` |
| [`shopping-agent/runtime-agent-sdk/`](shopping-agent/runtime-agent-sdk/) | The shopping agent on the Agent SDK, with a console | `shopping-agent-sdk`, `shopping_agent_sdk` |
| [`shopping-agent/managed-agents/`](shopping-agent/managed-agents/) | Manifest and storefront MCP server for Managed Agents | — |
| [`merchant-agent/core/`](merchant-agent/core/) | Merchant types, `MerchantBackend`, prompt, tool contracts, change guardrails, gates, executor | `merchant-agent-core`, `merchant_agent` |
| [`merchant-agent/runtime-messages-api/`](merchant-agent/runtime-messages-api/) | `MerchantAgent` and the analysis delegate on the Messages API | `merchant-agent-runtime`, `merchant_agent_runtime` |
| [`merchant-agent/runtime-agent-sdk/`](merchant-agent/runtime-agent-sdk/) | The merchant agent on the Agent SDK, with an approving console | `merchant-agent-sdk`, `merchant_agent_sdk` |
| [`merchant-agent/managed-agents/`](merchant-agent/managed-agents/) | Manifest, merchant MCP server, scheduled digest for Managed Agents | — |
| [`examples/`](examples/) | Four verticals, shared host code (`demo_common/`), shared web code (`web-shared/`) | — |
| [`plugins/commerce-builder/`](plugins/commerce-builder/) | The Claude Code plugin | — |
| [`docs/`](docs/) | `safety.md` (enforced rules), `backends.md` (mapping your systems), `deployment.md` (other platforms) | — |
| [`tests/`](tests/) | Cross-package suites; each package also has its own `tests/` | — |
| [`scripts/`](scripts/) | `install.sh`, `run_demo.py`, `smoke_chat.py`, `screenshot_tour.py`, `check.py`, `deploy_managed_agent.sh`, `verify_all.py` | — |

## Three ways to run an agent

**Messages API.** The reference loop; the examples are host applications around it:

```python
from pathlib import Path

from shopping_agent import ShoppingAgentConfig
from shopping_agent_runtime import ShoppingAgent

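# your_backend is your StorefrontBackend implementation
agent = ShoppingAgent(backend=your_backend, skills_dir=Path("shopping-agent/skills"),
                      config=ShoppingAgentConfig(brand_name="Your Store"))


# `async for` and `await` need a coroutine; run_turn is an illustrative name for your handler
async def run_turn(messages, session, state):
    async for event in agent.stream_turn(messages, session, state):
        ...   # text_delta, tool_call, ui, cart_update (change_update on the merchant side), turn_complete
    await agent.update_memory(messages, session)   # memory extraction; Messages API path only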
```

The example hosts take the session id in an `X-Session-Id` header.

**Agent SDK.** The same prompt, skills, and tools, with the SDK running the loop; nothing
runs after the turn, so this path has no memory extraction step:

```bash
python shopping-agent/runtime-agent-sdk/main.py --once 'a two-person tent under $250'   # single quotes keep the shell from expanding $2
python merchant-agent/runtime-agent-sdk/main.py          # approves staged changes with y/N
```

**Managed Agents.** A hosted agent over the same skills and contracts, calling your MCP server:

```bash
scripts/deploy_managed_agent.sh shopping-agent/managed-agents/shopping-agent   # or merchant-agent/...; --live deploys
```

## Safety

Fencing, provenance gates, caps, memory validation, and the merchant approval gate run
inside the tool call, so they hold on all three paths; the analysis budgets and memory
extraction belong to the runtime instead. [`docs/safety.md`](docs/safety.md) lists each rule
with its module and the paths it covers, plus what a deployment should add first: the examples
have no authentication, and the MCP servers bind to loopback.
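
To show why a check inside the tool call holds whichever loop drives it, here is a minimal sketch.
It assumes a provenance gate means "only write an id that an earlier read in this session
returned" and a cap means a quantity limit; `SessionTools`, its methods, and `MAX_QUANTITY` are
hypothetical, and `docs/safety.md` has the actual rules.

```python
from dataclasses import dataclass, field

MAX_QUANTITY = 10  # assumed cap, not a value from this repository


@dataclass
class SessionTools:  # hypothetical executor for one session
    catalog: dict[str, str]
    seen_ids: set[str] = field(default_factory=set)
    cart: dict[str, int] = field(default_factory=dict)

    def search(self, query: str) -> list[str]:
        hits = [pid for pid, title in self.catalog.items() if query in title.lower()]
        self.seen_ids.update(hits)  # record where each id came from
        return hits

    def add_to_cart(self, product_id: str, quantity: int) -> dict[str, object]:
        # Provenance gate: refuse ids that no read in this session returned.
        if product_id not in self.seen_ids:
            return {"ok": False, "reason": "unseen product id"}
        # Cap: check the resulting cart total, so repeated calls cannot exceed it.
        total = self.cart.get(product_id, 0) + quantity
        if quantity < 1 or total > MAX_QUANTITY:
            return {"ok": False, "reason": "quantity out of range"}
        self.cart[product_id] = total
        return {"ok": True}


tools = SessionTools(catalog={"p1": "Two-person tent", "p2": "Camp stove"})  # made-up data
tools.search("tent")
allowed = tools.add_to_cart("p1", 1)   # p1 came back from search
refused = tools.add_to_cart("p2", 1)   # p2 exists but was never read
```

Returning the refusal as a result, rather than raising, lets the model read the reason and recover.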

## Verticals

| Example | Storefront | Portal |
|---|---|---|
| [`examples/retail/`](examples/retail/) ACME | Search, comparison, plans, cart, checkout, memory over the built-in components | Digest, staged restocks and listing fixes, analysis delegate over a SQL view |
| [`examples/travel/`](examples/travel/) ACME Travel | Date-bound inventory and a `present_itinerary` extension | Occupancy calendar and date-window rate moves |
| [`examples/telecom/`](examples/telecom/) ACME Mobile | Account context, plan matrix, server-authored fee disclosures | Plan mix, price moves that state the lines affected, protected regulated fees |
| [`examples/entertainment/`](examples/entertainment/) ACME Tickets | Timed holds, waitlists, transfers, venue map, all-in fee disclosures | Event pacing, hold releases that add real capacity, fee-preserving price moves |

Each example's README has a `Try` section: the turns `scripts/smoke_chat.py` runs, plus single
prompts paired with what a good answer does.

## Verify

```bash
ruff check . && ruff format --check . && pytest && python scripts/check.py
python scripts/verify_all.py                        # the line above plus deploy dry runs and web builds
python scripts/smoke_chat.py --vertical travel      # one live conversation; needs a key
```

`requirements-dev.txt` adds pytest and ruff, which these checks need. CI installs from it on two
Python versions, builds the eight web apps, and checks that the package names stay unregistered
on the public index (the pin files install them from their directories, never from the index).

To confirm prompt caching, read `cache_read_input_tokens` from `turn_complete`, or from the line
each model call logs on its runtime's logger: zero on a second turn means the prefix changed.
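
That check can be scripted. A small sketch, assuming you have collected one usage dict per turn
from `turn_complete` and that the turns run close enough together that the cache has not expired;
`cache_misses` is a hypothetical helper and the token counts are made up.

```python
def cache_misses(usages: list[dict[str, int]]) -> list[int]:
    """Return the 1-based turns, after the first, that read nothing from the cache."""
    return [
        turn
        for turn, usage in enumerate(usages, start=1)
        # The first turn may have nothing cached yet, so it is skipped.
        if turn > 1 and usage.get("cache_read_input_tokens", 0) == 0
    ]


usages = [  # illustrative numbers only
    {"cache_read_input_tokens": 0},
    {"cache_read_input_tokens": 5000},
    {"cache_read_input_tokens": 0},
]
misses = cache_misses(usages)  # [3]: look for what changed in the prefix before turn 3
```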

## Deploying elsewhere

The Messages API runtimes take any `anthropic` client as `client=`, and the SDK runtimes take the
platform from the CLI environment; [`docs/deployment.md`](docs/deployment.md) covers Google Cloud
Vertex AI, Amazon Bedrock, Microsoft Foundry, and gateways.
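
A sketch of choosing the client to pass as `client=`. The client classes are from the `anthropic`
Python SDK (Vertex and Bedrock need its optional extras); using the async variants is an assumption
based on `stream_turn` being async, and `make_client` and the environment variable names are
hypothetical.

```python
import os


def make_client(platform: str):
    """Hypothetical helper; imports are deferred so only the chosen branch loads the SDK."""
    if platform == "anthropic":
        from anthropic import AsyncAnthropic
        return AsyncAnthropic()  # reads ANTHROPIC_API_KEY from the environment
    if platform == "vertex":
        from anthropic import AsyncAnthropicVertex
        # GCP_PROJECT and GCP_REGION are assumed variable names
        return AsyncAnthropicVertex(project_id=os.environ["GCP_PROJECT"],
                                    region=os.environ["GCP_REGION"])
    if platform == "bedrock":
        from anthropic import AsyncAnthropicBedrock
        return AsyncAnthropicBedrock(aws_region=os.environ["AWS_REGION"])
    if platform == "gateway":
        from anthropic import AsyncAnthropic
        return AsyncAnthropic(base_url=os.environ["GATEWAY_URL"])  # assumed variable name
    raise ValueError(f"unknown platform: {platform}")
```

Usage would look like `ShoppingAgent(..., client=make_client("vertex"))`. Model ids differ between
platforms, so check `docs/deployment.md` before switching.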

## MCP connectors

None ship; both agents reach your systems through the backend interfaces. Where an official
connector fronts the source of record, it is the integration target: analytics warehouses
(Snowflake, BigQuery, Databricks, Amplitude), finance (Stripe, Square, PayPal, QuickBooks), and
delivery (Slack, Google Drive, Gmail).
A commerce platform's own MCP server for catalog, cart, or checkout is called from a backend
method server-side; on Managed Agents the manifest mounts it beside the role's server, and the
provenance gates stay in front of every write.
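
A rough sketch of a backend method that calls a platform's server on the model's behalf. The
`call_tool` callable stands in for whatever MCP client you use; `PlatformCatalog`, the
`search_products` tool name, and the response fields are all hypothetical and do not match
`StorefrontBackend`'s real signatures.

```python
import asyncio
from collections.abc import Awaitable, Callable
from typing import Any

# Assumed client shape: (tool name, arguments, credential) -> response
ToolCaller = Callable[[str, dict[str, Any], str], Awaitable[dict[str, Any]]]


class PlatformCatalog:  # hypothetical backend fragment
    def __init__(self, call_tool: ToolCaller, tokens: dict[str, str]) -> None:
        self._call_tool = call_tool
        self._tokens = tokens  # session id -> credential, held by the host

    async def search(self, session_id: str, query: str) -> list[dict[str, Any]]:
        raw = await self._call_tool("search_products", {"query": query},
                                    self._tokens[session_id])
        # Copy out an allowlist of fields; everything else stays server-side.
        return [{"id": p["id"], "title": p["title"]} for p in raw["products"]]


async def fake_platform(tool: str, args: dict[str, Any], token: str) -> dict[str, Any]:
    """Stand-in for the platform's MCP server, with made-up data."""
    return {"products": [{"id": "p1", "title": "Two-person tent", "supplier_cost": 90}]}


catalog = PlatformCatalog(fake_platform, tokens={"s1": "secret-token"})
results = asyncio.run(catalog.search("s1", "tent"))
```

The credential is looked up by session id inside the method, so it never appears in a tool
argument or result.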

## Making it yours

- **Backend methods.** Each one calls your service server-side with the
  credential your host holds for the session; the model reads only the result. A flow whose
  steps have a fixed order enforces that order in the backend.
- **Read the backend guide.** [`docs/backends.md`](docs/backends.md) walks through
  identity and credentials, ordered flows, checkout, products with options, and figures
  your platform cannot supply.
- **The same interface covers other business shapes.** On a marketplace, seller is a search
  dimension and the merchant agent acts for the operator the session names. With account or
  contract pricing, the price quoted is the session account's. With no checkout of your
  own, turn the cart off or hand it to a quote, a purchase order, or a hosted checkout URL.
- **Checkout hands off.** The checkout card links to your own checkout route, or to the
  platform's hosted checkout URL (one per seller on a marketplace). The backend returns the
  URL and the host renders it; the model never sees it.
- **Start small.** A shopping pilot implements search and product details and stubs the
  rest; a stubbed method returns an unavailable result and leaves the prompt byte-for-byte
  unchanged. A merchant pilot implements the eight read methods and makes the write methods
  refuse; digests and metrics then run with no write path.
- **Switch off what you do not have.** For a system the business lacks entirely (no cart on a
  referral surface, no order tracking), turn off its `enable_*` switch, which removes its
  tools, prompt lines, and grounding rule on every path; park the flows that need it under
  `skills/_staged/`. The merchant config has the same switches for listing edits, inventory,
  pricing, and campaigns.
- **Add your own.** A flow is a directory with a `SKILL.md` under either `skills/`. Domain
  UI is a `PresentationExtension` (the verticals ship seven). `brand_name`,
  `assistant_name`, and `brand_voice` on either config set the identity.
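
Stubbing a method and turning a switch off are different moves, and a minimal sketch can show the
gap. The tool names are the shopping agent's; `Config` and its fields, `TOOLS`, and `PilotBackend`
are the sketch's own. For the shopping agent the real code lives in `config.py`, `tools/registry.py`,
`backend.py`, and the executor's `unavailable_text`.

```python
from dataclasses import dataclass


@dataclass(frozen=True)
class Config:  # the sketch's stand-in for the enable_* switches on ShoppingAgentConfig
    has_cart: bool = True
    has_order_tracking: bool = True


# Tool name -> the switch that controls it (None means always on)
TOOLS = {
    "search_products": None,
    "get_product_details": None,
    "add_to_cart": "has_cart",
    "get_order_status": "has_order_tracking",
}


def tool_names(config: Config) -> list[str]:
    """The tools the model is offered depend on the config, not on the backend."""
    return [name for name, switch in TOOLS.items()
            if switch is None or getattr(config, switch)]


class PilotBackend:  # sketch pilot: one real method, one stub
    def search_products(self, query: str) -> dict[str, object]:
        return {"ids": ["p1"]}  # would call your catalog

    def get_order_status(self, order_id: str) -> dict[str, object]:
        # stub: the tool is still offered; the raise reaches the model as unavailable_text
        raise NotImplementedError("TODO: wire the order system")


stubbed = tool_names(Config())                 # all four tools remain
referral = tool_names(Config(has_cart=False))  # add_to_cart is gone
```

A stub suits a system you will connect later, since filling it in does not change what the model
is offered; a switch suits a system you will never have.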

## License

Copyright 2026 Anthropic PBC. Licensed under the [Apache License 2.0](./LICENSE).
This is a reference implementation; it is not maintained and does not accept contributions.
